# Google Drive API v3 — Endpoint Reference

All requests go to `https://www.googleapis.com/drive/v3/` (or `/upload/drive/v3/` for content
uploads) with the header:

```
Authorization: Bearer ${GOOGLE_ACCESS_TOKEN}
Content-Type: application/json          # on any request with a JSON body
```

Official docs: `https://developers.google.com/workspace/drive/api/reference/rest/v3`.

**Every request should pass `fields=`** to select exactly the response fields you need — the default
field set is minimal. Use `fields=*` only when exploring, never in production loops. For
shared-drive files, pass `supportsAllDrives=true` on per-file calls that accept it
(get/update/copy/delete/download); `files.export` does not take the parameter.
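
A minimal sketch of these conventions with `curl`: base URL, bearer header, an explicit `fields=`,
and `supportsAllDrives=true`. The helper names `drive_get` and `file_meta` are hypothetical, and
`GOOGLE_ACCESS_TOKEN` is the variable from the header above.

```bash
# hypothetical helper: GET an endpoint under /drive/v3; extra args are passed to curl
# -G moves the --data-urlencode pairs into the query string
drive_get() {
  local endpoint=$1; shift
  curl -sSf -G "https://www.googleapis.com/drive/v3/${endpoint}" \
    -H "Authorization: Bearer ${GOOGLE_ACCESS_TOKEN}" \
    "$@"
}

# hypothetical helper: file_meta FILE_ID, requesting only four fields
file_meta() {
  drive_get "files/$1" \
    --data-urlencode "fields=id,name,mimeType,parents" \
    --data-urlencode "supportsAllDrives=true"
}
```

Call it as `file_meta FILE_ID`. The `-f` flag makes `curl` exit non-zero on HTTP errors; drop it when
you need to read the JSON error body.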

## Table of contents

- [About & identity](#about--identity)
- [Files](#files)
- [Search query language](#search-query-language)
- [Export MIME types](#export-mime-types)
- [Uploads](#uploads)
- [Permissions](#permissions)
- [Comments & replies](#comments--replies)
- [Revisions](#revisions)
- [Shared drives](#shared-drives)
- [Changes](#changes)

---

## About & identity

- **`GET /about`** — Current user, storage quota, supported import/export formats. Useful params: `fields=user,storageQuota,exportFormats,importFormats`.
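
A small sketch that reads the quota and prints the percentage used. It assumes `storageQuota`
carries `limit` and `usage` as string-encoded byte counts, with `limit` absent for unlimited
storage. The name `quota_percent` is hypothetical, and `sed` stands in for a real JSON parser.

```bash
# hypothetical helper: print storage use as an integer percentage
quota_percent() {
  local body usage limit
  body=$(curl -sSf -G "https://www.googleapis.com/drive/v3/about" \
    -H "Authorization: Bearer ${GOOGLE_ACCESS_TOKEN}" \
    --data-urlencode "fields=storageQuota(limit,usage)") || return 1

  # assumption: both values arrive as quoted digit strings
  usage=$(printf '%s\n' "$body" | sed -n 's/.*"usage": *"\([0-9]*\)".*/\1/p')
  limit=$(printf '%s\n' "$body" | sed -n 's/.*"limit": *"\([0-9]*\)".*/\1/p')

  # assumption: a missing limit means unlimited storage
  if [ -z "$limit" ]; then
    echo "unlimited"
  else
    echo "$((usage * 100 / limit))%"
  fi
}
```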

## Files

- **`GET /files`** — List / search. Params: `q`, `fields`, `orderBy`, `pageSize` (≤100; larger values are clamped), `pageToken`, `corpora` (`user` | `drive` | `allDrives` | `domain`), `driveId`, `includeItemsFromAllDrives`, `supportsAllDrives`, `spaces` (`drive` | `appDataFolder`).
- **`GET /files/{fileId}`** — File metadata. Params: `fields`, `supportsAllDrives`, `acknowledgeAbuse`. Add `?alt=media` to download binary content.
- **`GET /files/{fileId}/export`** — Export a Google Workspace file to another format. Param: `mimeType` (required). The exported content is limited to 10 MB.
- **`POST /files/{fileId}/download`** — Newer long-running-operation download: returns an `Operation` to poll, works for blobs and for exporting Workspace files (params: `mimeType`, `revisionId`). Prefer `?alt=media` / `export` for synchronous downloads.
- **`POST /files`** — Create a file (metadata-only). Body is a File resource: `name`, `mimeType`, `parents[]`, `description`, `properties{}`, `appProperties{}`. Use the `/upload` path prefix to include content.
- **`PATCH /files/{fileId}`** — Update metadata. Body: File resource fields to change. Params: `addParents`, `removeParents`, `supportsAllDrives`. Content updates use the `/upload` path prefix.
- **`POST /files/{fileId}/copy`** — Copy a file. Body: File resource for the copy (usually `name`, `parents[]`). Works on Workspace files too.
- **`DELETE /files/{fileId}`** — Permanently delete. Bypasses trash. Prefer `PATCH {"trashed": true}`.
- **`DELETE /files/trash`** — Empty the user's trash.
- **`GET /files/generateIds`** — Pre-allocate file IDs for later create calls. Params: `count`, `space`, `type`.
- **`POST /files/{fileId}/watch`** — Subscribe to changes via push channel (needs a publicly reachable webhook).
- **`GET /files/{fileId}/listLabels`** — List labels applied to a file.
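
Paging through `GET /files` can be sketched as a loop that feeds each response's `nextPageToken`
back as `pageToken`. The name `list_all_files` is hypothetical, and the token is pulled out with
`sed` only to keep the sketch dependency-free.

```bash
# hypothetical helper: list_all_files QUERY, printing one JSON page after another
list_all_files() {
  local token="" page
  while :; do
    # nextPageToken must be listed in fields, otherwise the loop sees only page one
    page=$(curl -sSf -G "https://www.googleapis.com/drive/v3/files" \
      -H "Authorization: Bearer ${GOOGLE_ACCESS_TOKEN}" \
      --data-urlencode "q=$1" \
      --data-urlencode "pageSize=100" \
      --data-urlencode "fields=nextPageToken,files(id,name)" \
      ${token:+--data-urlencode "pageToken=$token"}) || return 1
    printf '%s\n' "$page"

    # stop when the response carries no token
    token=$(printf '%s\n' "$page" | sed -n 's/.*"nextPageToken": *"\([^"]*\)".*/\1/p')
    [ -n "$token" ] || break
  done
}
```

Call it as `list_all_files "trashed = false"`. The loop ends on a missing token rather than a short
page, since a page can be partial before the end of the list.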

**Key File resource fields** (include in `fields=` as needed): `id`, `name`, `mimeType`,
`description`, `starred`, `trashed`, `parents[]`, `webViewLink`, `webContentLink`, `iconLink`,
`thumbnailLink`, `createdTime`, `modifiedTime`, `viewedByMeTime`, `sharedWithMeTime`, `owners[]`,
`lastModifyingUser`, `shared`, `ownedByMe`, `capabilities{}`, `size`, `md5Checksum`, `sha1Checksum`,
`sha256Checksum`, `headRevisionId`, `exportLinks{}`, `appProperties{}`, `properties{}`, `driveId`,
`teamDriveId`, `shortcutDetails{}`.
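
Two common metadata updates, sketched with hypothetical helpers: a move changes `parents[]` through
the `addParents` / `removeParents` query params, while a soft delete sets `trashed` in the body. IDs
are assumed to need no URL encoding.

```bash
# hypothetical helper: PATCH FILE_ID with a query string and a JSON body
patch_file() {
  curl -sSf -X PATCH \
    "https://www.googleapis.com/drive/v3/files/$1?supportsAllDrives=true&$2" \
    -H "Authorization: Bearer ${GOOGLE_ACCESS_TOKEN}" \
    -H "Content-Type: application/json" \
    -d "$3"
}

# move_file FILE_ID OLD_FOLDER_ID NEW_FOLDER_ID (parents go in the query, body stays empty)
move_file() { patch_file "$1" "removeParents=$2&addParents=$3&fields=id,parents" '{}'; }

# trash_file FILE_ID (recoverable, unlike DELETE)
trash_file() { patch_file "$1" "fields=id,trashed" '{"trashed": true}'; }
```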

## Search query language

The `q` param on `files.list`. Combine terms with `and` / `or`, negate with `not`, group with
parentheses. String literals use single quotes; escape `'` and `\` with `\`.

- **`name`** (`contains`, `=`, `!=`) — `name contains 'report'`
- **`fullText`** (`contains`) — `fullText contains '"exact phrase"'`
- **`mimeType`** (`contains`, `=`, `!=`) — `mimeType = 'application/pdf'`
- **`modifiedTime`** (`<=`, `<`, `=`, `!=`, `>`, `>=`) — `modifiedTime > '2024-01-01T12:00:00'`
- **`createdTime`** (same) — `createdTime >= '2024-06-01'`
- **`viewedByMeTime`** (same) — `viewedByMeTime > '2024-06-01'`
- **`trashed`** (`=`, `!=`) — `trashed = false`
- **`starred`** (`=`, `!=`) — `starred = true`
- **`parents`** (`in`) — `'FOLDER_ID' in parents`
- **`owners`** (`in`) — `'user@example.com' in owners`
- **`writers` / `readers`** (`in`) — `'user@example.com' in writers`
- **`sharedWithMe`** (`=`, `!=`) — `sharedWithMe = true`
- **`visibility`** (`=`, `!=`) — `visibility = 'anyoneWithLink'`
- **`properties`** (`has`) — `properties has { key='x' and value='y' }`
- **`appProperties`** (`has`) — `appProperties has { key='x' and value='y' }`
- **`shortcutDetails.targetId`** (`=`, `!=`) — `shortcutDetails.targetId = 'FILE_ID'`

`orderBy` values: `createdTime`, `folder`, `modifiedByMeTime`, `modifiedTime`, `name`,
`name_natural`, `quotaBytesUsed`, `recency`, `sharedWithMeTime`, `starred`, `viewedByMeTime`. Append
` desc` for descending, comma-separate for multiple keys: `folder,modifiedTime desc,name`.
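
A sketch of building `q` from untrusted input: escape `'` and `\` first, then let `curl` URL-encode
the whole expression together with `orderBy`. All three function names are hypothetical.

```bash
# hypothetical helper: prefix every backslash and single quote with a backslash
q_escape() { printf '%s' "$1" | sed "s/[\\\\']/\\\\&/g"; }

# hypothetical helper: build_q NAME_FRAGMENT FOLDER_ID
build_q() {
  printf "name contains '%s' and '%s' in parents and trashed = false" \
    "$(q_escape "$1")" "$(q_escape "$2")"
}

# hypothetical helper: first page of matches, folders first, newest next
search_folder() {
  curl -sSf -G "https://www.googleapis.com/drive/v3/files" \
    -H "Authorization: Bearer ${GOOGLE_ACCESS_TOKEN}" \
    --data-urlencode "q=$(build_q "$1" "$2")" \
    --data-urlencode "orderBy=folder,modifiedTime desc,name" \
    --data-urlencode "fields=files(id,name,modifiedTime)"
}
```

For example, `build_q "Bob's report" FOLDER_ID` prints
`name contains 'Bob\'s report' and 'FOLDER_ID' in parents and trashed = false`.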

## Export MIME types

`files.export` — source type → allowed targets:

- **Docs (`...apps.document`)** — `text/plain`, `text/markdown`, `text/html`, `application/zip` (HTML), `application/rtf`, `application/pdf`, `application/epub+zip`, `application/vnd.oasis.opendocument.text`, `application/vnd.openxmlformats-officedocument.wordprocessingml.document` (.docx)
- **Sheets (`...apps.spreadsheet`)** — `text/csv` (first sheet), `text/tab-separated-values`, `application/pdf`, `application/zip` (HTML), `application/vnd.oasis.opendocument.spreadsheet`, `application/vnd.openxmlformats-officedocument.spreadsheetml.sheet` (.xlsx)
- **Slides (`...apps.presentation`)** — `text/plain`, `application/pdf`, `application/vnd.oasis.opendocument.presentation`, `application/vnd.openxmlformats-officedocument.presentationml.presentation` (.pptx)
- **Drawings (`...apps.drawing`)** — `image/png`, `image/jpeg`, `image/svg+xml`, `application/pdf`
- **Apps Script (`...apps.script`)** — `application/vnd.google-apps.script+json`

Also queryable live from `GET /about?fields=exportFormats`.
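
Workspace files go through `export` and binary files through `?alt=media`, so a downloader has to
branch on the source `mimeType`. In this sketch the helper names are hypothetical and the default
target per type is an arbitrary pick from the list above.

```bash
# hypothetical helper: map a source mimeType to an export target (empty for non-exportable types)
export_target() {
  case "$1" in
    *apps.document|*apps.presentation|*apps.drawing) echo "application/pdf" ;;
    *apps.spreadsheet) echo "text/csv" ;;  # first sheet only
    *apps.script) echo "application/vnd.google-apps.script+json" ;;
  esac
}

# hypothetical helper: fetch_file FILE_ID SOURCE_MIME OUTPUT_PATH
fetch_file() {
  local base="https://www.googleapis.com/drive/v3/files/$1" target
  target=$(export_target "$2")
  if [ -n "$target" ]; then
    # --data-urlencode matters here: a raw "+" in the MIME type would decode as a space
    curl -sSf -G "${base}/export" -H "Authorization: Bearer ${GOOGLE_ACCESS_TOKEN}" \
      --data-urlencode "mimeType=${target}" -o "$3"
  else
    # assumption: anything unmapped is a binary file
    curl -sSf -L "${base}?alt=media&supportsAllDrives=true" \
      -H "Authorization: Bearer ${GOOGLE_ACCESS_TOKEN}" -o "$3"
  fi
}
```

Items with no binary content, such as folders, fall into the second branch and should be expected to
fail there.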

## Uploads

Three `uploadType` modes on the `/upload` endpoint (`https://www.googleapis.com/upload/drive/v3/files`):

- **`media`** (≤5 MB, content only, no metadata) — `POST` or `PATCH` with `Content-Type: <file type>` and raw body.
- **`multipart`** (≤5 MB, metadata + content in one call) — `multipart/related` body (or curl `-F` form parts). Part 1: JSON metadata, part 2: content.
- **`resumable`** (>5 MB, or when network reliability matters):
  1. `POST ?uploadType=resumable` with metadata JSON and `X-Upload-Content-Type` / `X-Upload-Content-Length` headers. The response's `Location` header is the session URI.
  2. `PUT` the content to the session URI (in one go, or in 256 KiB-multiple chunks with `Content-Range`).
  3. On interruption, send an empty `PUT` with `Content-Range: bytes */<total>` to query progress, then resume.
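
A sketch of the `multipart` mode that assembles the `multipart/related` body by hand, so the part
order is explicit. The helper names and boundary format are hypothetical, and the boundary is
assumed not to occur inside the file.

```bash
# hypothetical helper: multipart_body BOUNDARY METADATA_JSON MIME FILE
multipart_body() {
  # part 1 (JSON metadata), then the headers of part 2; lines end in CRLF
  printf '%s\r\n' "--$1" 'Content-Type: application/json; charset=UTF-8' '' "$2" \
    "--$1" "Content-Type: $3" ''
  cat "$4"                       # part 2: raw content
  printf '\r\n%s\r\n' "--$1--"   # closing delimiter
}

# hypothetical helper: upload_multipart FILE MIME METADATA_JSON
upload_multipart() {
  local boundary
  boundary="drive_part_$$_$(date +%s)"  # assumption: not present in the file bytes
  multipart_body "$boundary" "$3" "$2" "$1" | curl -sSf -X POST \
    "https://www.googleapis.com/upload/drive/v3/files?uploadType=multipart&fields=id,name" \
    -H "Authorization: Bearer ${GOOGLE_ACCESS_TOKEN}" \
    -H "Content-Type: multipart/related; boundary=${boundary}" \
    --data-binary @-
}
```

Call it as `upload_multipart notes.txt text/plain '{"name":"notes.txt","parents":["FOLDER_ID"]}'`.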

Resumable start:

```bash
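# assumption: gdrive is a thin curl wrapper that adds the auth header; skip if already defined
gdrive() { curl -sS -H "Authorization: Bearer ${GOOGLE_ACCESS_TOKEN}" "$@"; }

# file size: wc -c is portable across GNU and BSD/macOS (stat -c %s is GNU-only)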
SIZE=$(wc -c < demo.mp4 | tr -d ' ')

RESP=$(gdrive -X POST -i \
  "https://www.googleapis.com/upload/drive/v3/files?uploadType=resumable&fields=id" \
  -H "Content-Type: application/json; charset=UTF-8" \
  -H "X-Upload-Content-Type: video/mp4" \
  -H "X-Upload-Content-Length: ${SIZE}" \
  -d '{"name":"demo.mp4","parents":["FOLDER_ID"]}')
SESSION_URI=$(printf '%s' "$RESP" | grep -i '^location:' | tr -d '\r' | awk '{print $2}')

# guard: no Location header means the session was not created — print the error and stop
if [ -z "$SESSION_URI" ]; then printf '%s\n' "$RESP" >&2; else
  curl -sS -X PUT "${SESSION_URI}" -H "Content-Type: video/mp4" --data-binary "@demo.mp4"
fi
```
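
Resuming after an interruption can be sketched as follows. It assumes the progress query answers
`200`/`201` when the upload is complete and `308` otherwise, with a `Range: bytes=0-N` header once
any bytes are stored. The helper names are hypothetical.

```bash
# hypothetical helper: read response headers on stdin, print the first byte offset still missing
next_offset() {
  local last
  last=$(sed -n 's/^[Rr]ange: *bytes=0-\([0-9]*\).*/\1/p')
  echo $(( ${last:--1} + 1 ))  # no Range header: nothing stored yet, start at 0
}

# hypothetical helper: resume_upload SESSION_URI FILE MIME
resume_upload() {
  local total headers code offset
  total=$(wc -c < "$2" | tr -d ' ')

  # empty PUT that only asks how much the server has
  headers=$(curl -sS -o /dev/null -D - -X PUT "$1" \
    -H "Content-Length: 0" -H "Content-Range: bytes */${total}" | tr -d '\r')
  code=$(printf '%s\n' "$headers" | awk '/^HTTP/ { c = $2 } END { print c }')
  case "$code" in
    200|201) return 0 ;;  # already complete
    308) ;;               # incomplete, continue below
    *) echo "session unusable (HTTP ${code}); start a new one" >&2; return 1 ;;
  esac

  # send the remainder in one request; tail -c +N is 1-indexed
  offset=$(printf '%s\n' "$headers" | next_offset)
  tail -c +$((offset + 1)) "$2" | curl -sSf -X PUT "$1" \
    -H "Content-Type: $3" \
    -H "Content-Range: bytes ${offset}-$((total - 1))/${total}" \
    --data-binary @-
}
```

The remainder is the final chunk, so it does not have to be a 256 KiB multiple. `--data-binary @-`
buffers its input in memory, so very large remainders are better sent in chunks.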

## Permissions

- **`GET /files/{fileId}/permissions`** — List. Params: `fields`, `pageSize`, `pageToken`, `supportsAllDrives`, `includePermissionsForView` (`published`).
- **`POST /files/{fileId}/permissions`** — Create. Body: `{type, role, emailAddress | domain}`. Params: `sendNotificationEmail`, `emailMessage`, `transferOwnership`, `moveToNewOwnersRoot`, `supportsAllDrives`.
- **`GET / PATCH / DELETE /files/{fileId}/permissions/{permissionId}`** — Read / change role / revoke. PATCH body: `{role}`. Param `removeExpiration` clears an expiry.

`type`: `user` or `group` (set `emailAddress`), `domain` (set `domain`), `anyone` (set neither).
`role`: `owner`, `organizer`, `fileOrganizer`, `writer`, `commenter`, `reader`; `organizer` and
`fileOrganizer` apply only in shared drives. `expirationTime` (RFC 3339) is settable on `user` /
`group` permissions with role ≠ `owner`. Transferring ownership requires `transferOwnership=true`
and `role=owner`.
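
A sketch of the grant / change / revoke cycle. The helper names are hypothetical, arguments are
assumed to need no JSON escaping, and it assumes `expirationTime` is accepted at creation for the
file in question.

```bash
# hypothetical helper: perm_call METHOD URL_SUFFIX [JSON_BODY]
perm_call() {
  curl -sSf -X "$1" "https://www.googleapis.com/drive/v3/files/$2" \
    -H "Authorization: Bearer ${GOOGLE_ACCESS_TOKEN}" \
    ${3:+-H "Content-Type: application/json" -d "$3"}
}

# share_reader FILE_ID EMAIL RFC3339_EXPIRY (read access, no notification email)
share_reader() {
  perm_call POST "$1/permissions?sendNotificationEmail=false&supportsAllDrives=true&fields=id" \
    "$(printf '{"type":"user","role":"reader","emailAddress":"%s","expirationTime":"%s"}' "$2" "$3")"
}

# set_role FILE_ID PERMISSION_ID ROLE
set_role() {
  perm_call PATCH "$1/permissions/$2?supportsAllDrives=true&fields=id,role" "{\"role\":\"$3\"}"
}

# revoke FILE_ID PERMISSION_ID
revoke() { perm_call DELETE "$1/permissions/$2?supportsAllDrives=true"; }
```

Keep the `id` returned by `share_reader`: later calls address the grant by permission ID, not by
email.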

## Comments & replies

- **`GET /files/{fileId}/comments`** — List. Params: `fields` (must include comment subfields, e.g. `comments(id,content,author,resolved,replies)`), `pageSize`, `pageToken`, `includeDeleted`, `startModifiedTime`.
- **`POST /files/{fileId}/comments`** — Create. Body: `{"content": "..."}`. Optional `anchor` / `quotedFileContent` for anchored comments.
- **`GET / PATCH / DELETE /files/{fileId}/comments/{commentId}`** — Read / edit / delete.
- **`GET / POST /files/{fileId}/comments/{commentId}/replies`** — List / add a reply. Body: `{"content": "..."}` or `{"action": "resolve"}` / `{"action": "reopen"}`.
- **`GET / PATCH / DELETE .../replies/{replyId}`** — Per-reply ops.

Comment endpoints require an explicit `fields=` param — there is no default.
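
A sketch of posting a comment and resolving it through a reply, with `fields=` on both calls. The
helper names are hypothetical, and `json_escape` assumes single-line text without control
characters.

```bash
# hypothetical helper: escape backslashes and double quotes (single-line input only)
json_escape() { printf '%s' "$1" | sed 's/[\\"]/\\&/g'; }

# hypothetical helper: comments_post URL_SUFFIX JSON_BODY
comments_post() {
  curl -sSf -X POST "https://www.googleapis.com/drive/v3/files/$1" \
    -H "Authorization: Bearer ${GOOGLE_ACCESS_TOKEN}" \
    -H "Content-Type: application/json" \
    -d "$2"
}

# add_comment FILE_ID TEXT
add_comment() {
  comments_post "$1/comments?fields=id,content" "{\"content\": \"$(json_escape "$2")\"}"
}

# resolve_comment FILE_ID COMMENT_ID (resolving is a reply action)
resolve_comment() {
  comments_post "$1/comments/$2/replies?fields=id,action" '{"action": "resolve"}'
}
```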

## Revisions

- **`GET /files/{fileId}/revisions`** — List. Params: `fields`, `pageSize`, `pageToken`.
- **`GET /files/{fileId}/revisions/{revisionId}`** — Metadata. `?alt=media` downloads that revision's content (binary files only).
- **`PATCH /files/{fileId}/revisions/{revisionId}`** — Body: `{"keepForever": true}` to pin, `{"published": true}` to publish (Workspace files).
- **`DELETE /files/{fileId}/revisions/{revisionId}`** — Delete a non-head revision.
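
A sketch of saving an older version of a binary file. It pins the revision first, on the assumption
that an unpinned revision may be purged or refused for download. The name `save_revision` is
hypothetical.

```bash
# hypothetical helper: save_revision FILE_ID REVISION_ID OUTPUT_PATH
save_revision() {
  local url="https://www.googleapis.com/drive/v3/files/$1/revisions/$2"

  # pin the revision (assumption: needed before downloading); abort if that fails
  curl -sSf -X PATCH "${url}?fields=id,keepForever" \
    -H "Authorization: Bearer ${GOOGLE_ACCESS_TOKEN}" \
    -H "Content-Type: application/json" \
    -d '{"keepForever": true}' -o /dev/null || return 1

  # download that revision's bytes
  curl -sSf -L "${url}?alt=media" \
    -H "Authorization: Bearer ${GOOGLE_ACCESS_TOKEN}" -o "$3"
}
```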

## Shared drives

- **`GET /drives`** — List shared drives the user is a member of. Params: `pageSize`, `pageToken`, `q`, `useDomainAdminAccess`.
- **`GET / PATCH / DELETE /drives/{driveId}`** — Read / rename-or-restrict / delete a shared drive.
- **`POST /drives`** — Create. Requires a client-generated `requestId` query param for idempotency. Body: `{"name": "..."}`.
- **`POST /drives/{driveId}/hide` / `/unhide`** — Hide/unhide from the user's default view.

When working inside a shared drive, pass `driveId`, `corpora=drive`,
`includeItemsFromAllDrives=true`, `supportsAllDrives=true` on `files.list`, and
`supportsAllDrives=true` on per-file calls that accept it (get/update/copy/delete/download —
`files.export` does not).
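
A sketch of creating a shared drive idempotently and listing its contents with all four params. The
helper names are hypothetical, and the drive name is assumed to need no JSON escaping.

```bash
# hypothetical helper: create_drive REQUEST_ID NAME
# the caller owns REQUEST_ID so that a retry can reuse the same value
create_drive() {
  curl -sSf -X POST "https://www.googleapis.com/drive/v3/drives?requestId=$1&fields=id,name" \
    -H "Authorization: Bearer ${GOOGLE_ACCESS_TOKEN}" \
    -H "Content-Type: application/json" \
    -d "{\"name\": \"$2\"}"
}

# hypothetical helper: list_drive DRIVE_ID (first page only)
list_drive() {
  curl -sSf -G "https://www.googleapis.com/drive/v3/files" \
    -H "Authorization: Bearer ${GOOGLE_ACCESS_TOKEN}" \
    --data-urlencode "driveId=$1" \
    --data-urlencode "corpora=drive" \
    --data-urlencode "includeItemsFromAllDrives=true" \
    --data-urlencode "supportsAllDrives=true" \
    --data-urlencode "fields=nextPageToken,files(id,name)"
}
```

Generate the ID once (for example `REQ=$(uuidgen)`) and pass the same `$REQ` on every retry; a fresh
ID per attempt defeats the idempotency check.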

## Changes

The changes feed is a cursor-based log of every modification visible to the user — the right way to
sync incrementally instead of re-listing.

- **`GET /changes/startPageToken`** — Get the initial cursor. Params: `driveId`, `supportsAllDrives`.
- **`GET /changes`** — Fetch changes since a cursor. Params: `pageToken` (required), `pageSize`, `includeRemoved`, `restrictToMyDrive`, `spaces`, `driveId`, `includeItemsFromAllDrives`, `supportsAllDrives`, `fields`. Response has `nextPageToken` (more pages) or `newStartPageToken` (caught up — store it for next time).
- **`POST /changes/watch`** — Push notifications for the changes feed.
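
The cursor handling above can be sketched as a loop that keeps the token in a local file. The helper
names and the cursor file are hypothetical, and `sed` stands in for a real JSON parser.

```bash
# hypothetical helper: print the string value of key $1 from JSON on stdin
json_str() { sed -n "s/.*\"$1\": *\"\([^\"]*\)\".*/\1/p"; }

# hypothetical helper: GET an endpoint under /drive/v3; extra args are passed to curl
changes_get() {
  local endpoint=$1; shift
  curl -sSf -G "https://www.googleapis.com/drive/v3/${endpoint}" \
    -H "Authorization: Bearer ${GOOGLE_ACCESS_TOKEN}" "$@"
}

# hypothetical helper: sync_changes CURSOR_FILE, printing each page of changes
sync_changes() {
  local token page next
  if [ ! -s "$1" ]; then
    # first run: record the starting cursor, nothing to report yet
    page=$(changes_get changes/startPageToken --data-urlencode "fields=startPageToken") || return 1
    printf '%s\n' "$page" | json_str startPageToken > "$1"
    return 0
  fi

  token=$(cat "$1")
  while :; do
    page=$(changes_get changes \
      --data-urlencode "pageToken=${token}" \
      --data-urlencode "fields=nextPageToken,newStartPageToken,changes(fileId,removed)") || return 1
    printf '%s\n' "$page"
    next=$(printf '%s\n' "$page" | json_str nextPageToken)
    [ -n "$next" ] || break
    token=$next
  done

  # caught up: advance the stored cursor only after the last page
  next=$(printf '%s\n' "$page" | json_str newStartPageToken)
  [ -n "$next" ] || return 1
  printf '%s\n' "$next" > "$1"
}
```

Because the cursor is written last, a failed run replays from the old token, so consumers should
tolerate seeing the same change twice. Fetch the start token before the initial full listing so that
edits made during the listing are not missed.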
